# Build an MCP App
Source: https://modelcontextprotocol.io/extensions/apps/build

Getting started guide for building interactive UI applications with MCP Apps

## Prerequisites

You'll need [Node.js](https://nodejs.org/en/download) 20 or higher. Familiarity
with [MCP tools](/specification/latest/server/tools) and
[resources](/specification/latest/server/resources) is recommended since MCP
Apps combine both primitives. Experience with the
[MCP TypeScript SDK](https://github.com/modelcontextprotocol/typescript-sdk)
will help you better understand the server-side patterns.

## Getting started

The fastest way to create an MCP App is to use an AI coding agent with the MCP
Apps skill. If you prefer to set up a project manually, skip to
[Manual setup](#manual-setup).

### Using an AI coding agent

AI coding agents with Skills support can scaffold a complete MCP App project for
you. Skills are folders of instructions and resources that your agent loads when
relevant. They teach the AI how to perform specialized tasks like creating MCP
Apps.

The `create-mcp-app` skill includes architecture guidance, best practices, and
working examples that the agent uses to generate your project.

**1. Install the skill**

If you are using Claude Code, you can install the skill directly with:

```
/plugin marketplace add modelcontextprotocol/ext-apps
/plugin install mcp-apps@modelcontextprotocol-ext-apps
```

You can also use the [Vercel Skills CLI](https://skills.sh/) to install skills across different AI coding agents:

```bash theme={null}
npx skills add modelcontextprotocol/ext-apps
```

Alternatively, you can install the skill manually by cloning the ext-apps repository:

```bash theme={null}
git clone https://github.com/modelcontextprotocol/ext-apps.git
```

Then copy the skill to the appropriate location for your agent:

| Agent | Skills directory (macOS/Linux) | Skills directory (Windows) |
| - | - | - |
| [Claude Code](https://docs.anthropic.com/en/docs/claude-code/skills) | `~/.claude/skills/` | `%USERPROFILE%\.claude\skills\` |
| [VS Code](https://code.visualstudio.com/docs/copilot/customization/agent-skills) and [GitHub Copilot](https://docs.github.com/en/copilot/concepts/agents/about-agent-skills) | `~/.copilot/skills/` | `%USERPROFILE%\.copilot\skills\` |
| [Gemini CLI](https://geminicli.com/docs/cli/skills/) | `~/.gemini/skills/` | `%USERPROFILE%\.gemini\skills\` |
| [Cline](https://cline.bot/blog/cline-3-48-0-skills-and-websearch-make-cline-smarter) | `~/.cline/skills/` | `%USERPROFILE%\.cline\skills\` |
| [Goose](https://goose-docs.ai/docs/guides/context-engineering/using-skills/) | `~/.config/goose/skills/` | `%USERPROFILE%\.config\goose\skills\` |
| [Codex](https://developers.openai.com/codex/skills/) | `~/.codex/skills/` | `%USERPROFILE%\.codex\skills\` |
| [Cursor](https://cursor.com/docs/context/skills) | `~/.cursor/skills/` | `%USERPROFILE%\.cursor\skills\` |

> [!NOTE]
>
> This list is not comprehensive. Other agents may support skills in different locations; check your agent's documentation.

For example, with Claude Code you can install the skill globally (available in all projects):

```bash macOS/Linux theme={null}
mkdir -p ~/.claude/skills && cp -r ext-apps/plugins/mcp-apps/skills/create-mcp-app ~/.claude/skills/create-mcp-app
```

```powershell Windows theme={null}
New-Item -ItemType Directory -Force -Path $env:USERPROFILE\.claude\skills | Out-Null; Copy-Item -Recurse ext-apps\plugins\mcp-apps\skills\create-mcp-app $env:USERPROFILE\.claude\skills\create-mcp-app
```

Or install it for a single project only by copying to `.claude/skills/` in your project directory:

```bash macOS/Linux theme={null}
mkdir -p .claude/skills && cp -r ext-apps/plugins/mcp-apps/skills/create-mcp-app .claude/skills/create-mcp-app
```

```powershell Windows theme={null}
New-Item -ItemType Directory -Force -Path .claude\skills | Out-Null; Copy-Item -Recurse ext-apps\plugins\mcp-apps\skills\create-mcp-app .claude\skills\create-mcp-app
```
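
For other agents, only the copy destination changes. As a minimal sketch, the hypothetical `skillDestination` helper below builds that path from the directories in the table above. The short agent keys are made up for this example.

```typescript
// Skills directories from the table, relative to the home directory.
// The keys are hypothetical labels, not official agent identifiers.
const SKILLS_DIRS = {
  "claude-code": [".claude", "skills"],
  copilot: [".copilot", "skills"],
  gemini: [".gemini", "skills"],
  cline: [".cline", "skills"],
  goose: [".config", "goose", "skills"],
  codex: [".codex", "skills"],
  cursor: [".cursor", "skills"],
} as const;

// Hypothetical helper: where to copy create-mcp-app for a given agent.
function skillDestination(
  agent: keyof typeof SKILLS_DIRS,
  home: string,
  windows = false,
): string {
  const separator = windows ? "\\" : "/";
  return [home, ...SKILLS_DIRS[agent], "create-mcp-app"].join(separator);
}

console.log(skillDestination("goose", "~"));
// ~/.config/goose/skills/create-mcp-app
console.log(skillDestination("cursor", "%USERPROFILE%", true));
// %USERPROFILE%\.cursor\skills\create-mcp-app
```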

To verify that the skill is installed, ask your agent "What skills do you have access to?" You should see `create-mcp-app` among the available skills.

**2. Create your app**

Ask your AI coding agent to build it:

```
Create an MCP App that displays a color picker
```

The agent should recognize that the `create-mcp-app` skill is relevant, load its instructions, and scaffold a complete project with server, UI, and configuration files.

![Creating a new MCP App with Claude Code](https://mintcdn.com/mcp/GU_E-622SLWFdCrP/images/quickstart-apps/create-mcp-app-skill.gif?s=6c3a3b8a7590b5e97b5c3d8480a9ab12)

Creating a new MCP App with Claude Code

**3. Run your app**

```bash macOS/Linux theme={null}
npm install && npm run build && npm run serve
```

```powershell Windows theme={null}
npm install; npm run build; npm run serve
```

> [!TIP]
>
> Run the commands above from the **app folder** that the agent created.

**4. Test your app**

Follow the instructions in [Testing your app](#testing-your-app) below. For the color picker example, start a new chat and ask Claude to show you a color picker.

![Testing the color picker in Claude](https://mintcdn.com/mcp/GU_E-622SLWFdCrP/images/quickstart-apps/test-color-picker.gif?s=09413b99bc31d7edc7f9aa22df4faa6a)

Testing the color picker in Claude

### Manual setup

If you're not using an AI coding agent, or prefer to understand the setup
process, follow these steps.

**1. Create the project structure**

A typical MCP App project separates the server code from the UI code:

* `my-mcp-app/`
  * `package.json`
  * `tsconfig.json`
  * `vite.config.ts`
  * `server.ts`
  * `mcp-app.html`
  * `src/`
    * `mcp-app.ts`

The server registers the tool and serves the UI resource. The host renders that resource in a sandboxed iframe with a deny-by-default Content Security Policy (CSP). If your app loads separate CSS and JS assets, you can either [configure CSP](https://apps.extensions.modelcontextprotocol.io/api/documents/Patterns.html#configuring-csp-and-cors) to allow them or bundle them into the HTML with a tool like `vite-plugin-singlefile`. This tutorial bundles them.
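
If you take the CSP route instead, the resource has to tell the host which external origins it needs. The sketch below shows one possible shape for that declaration. The `_meta.ui.csp` location, the `resourceDomains` and `connectDomains` field names, and the MIME type string are assumptions to confirm against the linked CSP guide; the `uiContent` helper and the `example.com` origins are hypothetical.

```typescript
// Assumed field names: confirm against the MCP Apps CSP documentation.
interface UiCsp {
  resourceDomains?: string[]; // origins for scripts, styles, and images
  connectDomains?: string[]; // origins for fetch or WebSocket requests
}

// Hypothetical helper: builds one entry of a resource's `contents` array.
function uiContent(uri: string, mimeType: string, html: string, csp: UiCsp) {
  return { uri, mimeType, text: html, _meta: { ui: { csp } } };
}

const entry = uiContent(
  "ui://get-time/mcp-app.html",
  "text/html;profile=mcp-app", // assumed value; prefer RESOURCE_MIME_TYPE
  '<script src="https://cdn.example.com/app.js"></script>',
  {
    resourceDomains: ["https://cdn.example.com"], // hypothetical CDN
    connectDomains: ["https://api.example.com"], // hypothetical API
  },
);

console.log(JSON.stringify(entry._meta));
```

Under a deny-by-default policy, any origin you leave out stays blocked, so list only the origins the app actually uses.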

**2. Install dependencies**

```bash theme={null}
npm install @modelcontextprotocol/ext-apps @modelcontextprotocol/server @modelcontextprotocol/node @modelcontextprotocol/express express cors
npm install -D typescript vite vite-plugin-singlefile @types/express @types/cors tsx
```

The `ext-apps` package provides helpers for both the server side (registering tools and resources) and the client side (the `App` class for UI-to-host communication). This tutorial uses Vite with `vite-plugin-singlefile` to bundle the UI and its assets into a single HTML file. That choice is optional: you can use any bundler, or serve unbundled files if you [configure CSP](https://apps.extensions.modelcontextprotocol.io/api/documents/Patterns.html#configuring-csp-and-cors).
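
Whichever bundler you pick, it helps to confirm that the built HTML no longer points at separate files. The hypothetical `findExternalAssets` check below is a rough sketch: it scans double-quoted `src` and `href` attributes with a regular expression rather than a real HTML parser, so it can miss cases or flag strings inside inline scripts.

```typescript
// Hypothetical check: lists asset URLs that the HTML still loads separately.
function findExternalAssets(html: string): string[] {
  const pattern = /<(?:script|link|img)\b[^>]*?\s(?:src|href)="([^"]+)"/gi;
  return [...html.matchAll(pattern)]
    .map((match) => match[1])
    .filter((url) => !url.startsWith("data:")); // data: URLs are already inline
}

const unbundled =
  '<link rel="stylesheet" href="/style.css">' +
  '<script type="module" src="/src/mcp-app.ts"></script>';
const bundled = '<style>p{margin:0}</style><script type="module">run()</script>';

console.log(findExternalAssets(unbundled).join(", ")); // /style.css, /src/mcp-app.ts
console.log(findExternalAssets(bundled).length); // 0
```

An empty result for `dist/mcp-app.html` suggests the page can load without extra CSP entries for scripts and styles.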

**3. Configure the project**

> [tab] package.json
>
> The `"type": "module"` setting enables ES module syntax. The `serve` script runs your server using `tsx` for TypeScript execution.
>
> ```json theme={null}
> {
>   "type": "module",
>   "scripts": {
>     "build": "vite build",
>     "serve": "npx tsx server.ts"
>   }
> }
> ```

> [tab] tsconfig.json
>
> The TypeScript configuration targets modern JavaScript (`ES2022`) and uses ESNext modules with bundler resolution, which works well with Vite. The `include` array covers both the server code in the root and UI code in `src/`.
>
> ```json theme={null}
> {
>   "compilerOptions": {
>     "target": "ES2022",
>     "module": "ESNext",
>     "moduleResolution": "bundler",
>     "strict": true,
>     "esModuleInterop": true,
>     "skipLibCheck": true,
>     "outDir": "dist"
>   },
>   "include": ["*.ts", "src/**/*.ts"]
> }
> ```

> [tab] vite.config.ts
>
> ```typescript theme={null}
> import { defineConfig } from "vite";
> import { viteSingleFile } from "vite-plugin-singlefile";
>
> export default defineConfig({
>   plugins: [viteSingleFile()],
>   build: {
>     outDir: "dist",
>     rollupOptions: {
>       input: "mcp-app.html",
>     },
>   },
> });
> ```

**4. Build the project**

With the project structure and configuration in place, continue to [Building an MCP App](#building-an-mcp-app) below to implement the server and UI.

## Building an MCP App

Let's build a simple app that displays the current server time. This example
demonstrates the full pattern: registering a tool with UI metadata, serving the
bundled HTML as a resource, and building a UI that communicates with the server.

### Server implementation

The server needs to do two things: register a tool that includes the
`_meta.ui.resourceUri` field, and register a resource handler that serves the
bundled HTML. Here's the complete server file:

```typescript theme={null}
// server.ts
import { originValidation } from "@modelcontextprotocol/express";
import { toNodeHandler } from "@modelcontextprotocol/node";
import { createMcpHandler, McpServer } from "@modelcontextprotocol/server";
import {
  registerAppTool,
  registerAppResource,
  RESOURCE_MIME_TYPE,
} from "@modelcontextprotocol/ext-apps/server";
import cors from "cors";
import express from "express";
import fs from "node:fs/promises";
import path from "node:path";

console.log("Starting MCP App server...");

// The ui:// scheme tells hosts this is an MCP App resource.
// The path structure is arbitrary; organize it however makes sense for your app.
const resourceUri = "ui://get-time/mcp-app.html";

// Called once per request, so concurrent requests don't share a server
function createServer() {
  const server = new McpServer({
    name: "My MCP App Server",
    version: "1.0.0",
  });

  // Register the tool that returns the current time
  registerAppTool(
    server,
    "get-time",
    {
      title: "Get Time",
      description: "Returns the current server time.",
      _meta: { ui: { resourceUri } },
    },
    async () => {
      const time = new Date().toISOString();
      return {
        content: [{ type: "text", text: time }],
      };
    },
  );

  // Register the resource that serves the bundled HTML
  registerAppResource(
    server,
    resourceUri,
    resourceUri,
    { mimeType: RESOURCE_MIME_TYPE },
    async () => {
      const html = await fs.readFile(
        path.join(import.meta.dirname, "dist", "mcp-app.html"),
        "utf-8",
      );
      return {
        contents: [
          { uri: resourceUri, mimeType: RESOURCE_MIME_TYPE, text: html },
        ],
      };
    },
  );

  return server;
}

// Expose the MCP server over HTTP
const expressApp = express();
expressApp.use(cors());
// Reject browser requests from any other site
expressApp.use(originValidation(["localhost", "claude.ai"]));
expressApp.use(express.json());

const handler = toNodeHandler(createMcpHandler(createServer));
expressApp.all("/mcp", (req, res) => void handler(req, res, req.body));

expressApp.listen(3001, (err) => {
  if (err) {
    console.error("Error starting server:", err);
    process.exit(1);
  }
  console.log("Server listening on http://localhost:3001/mcp");
});
```

Let's break down the key parts:

* **`resourceUri`**: The `ui://` scheme tells hosts this is an MCP App resource.
  The path structure is arbitrary.
* **`registerAppTool`**: Registers a tool with the `_meta.ui.resourceUri` field.
  When the host calls this tool, it fetches and renders the UI, then passes the
  tool result to the UI once the result arrives.
* **`registerAppResource`**: Serves the bundled HTML when the host requests the UI resource.
* **Express server**: Exposes the MCP server over HTTP on port 3001.
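
The Express server also limits which sites may call it from a browser. To illustrate the idea, here is a minimal hostname allowlist. The `isAllowedOrigin` function is hypothetical, and its rules (ignoring ports, accepting requests with no `Origin` header) are assumptions rather than a description of how `originValidation` behaves.

```typescript
// Hypothetical allowlist check, not the implementation of originValidation.
function isAllowedOrigin(
  originHeader: string | undefined,
  allowedHosts: string[],
): boolean {
  // Assumption: requests without an Origin header (non-browser clients) pass.
  if (originHeader === undefined) return true;
  try {
    // Compare hostnames only, so any port on an allowed host matches.
    return allowedHosts.includes(new URL(originHeader).hostname);
  } catch {
    // Unparseable values, such as the literal "null", are rejected.
    return false;
  }
}

const allowedHosts = ["localhost", "claude.ai"];
console.log(isAllowedOrigin("http://localhost:8080", allowedHosts)); // true
console.log(isAllowedOrigin("https://attacker.example", allowedHosts)); // false
```

Parsing the header and matching the exact hostname avoids the trap of substring checks, which would accept a host like `claude.ai.attacker.example`.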

### UI implementation

The UI consists of an HTML page and a TypeScript module that uses the `App`
class to communicate with the host. Here's the HTML:

```html theme={null}
<!-- mcp-app.html -->
<!DOCTYPE html>
<html lang="en">
  <head>
    <meta charset="UTF-8" />
    <title>Get Time App</title>
  </head>
  <body>
    <p>
      <strong>Server Time:</strong>
      <code id="server-time">Loading...</code>
    </p>
    <button id="get-time-btn">Get Server Time</button>
    <script type="module" src="/src/mcp-app.ts"></script>
  </body>
</html>
```

And the TypeScript module:

```typescript theme={null}
// src/mcp-app.ts
import { App } from "@modelcontextprotocol/ext-apps";

const serverTimeEl = document.getElementById("server-time")!;
const getTimeBtn = document.getElementById("get-time-btn")!;

const app = new App({ name: "Get Time App", version: "1.0.0" });

// Establish communication with the host
app.connect();

// Handle the initial tool result pushed by the host
app.ontoolresult = (result) => {
  const time = result.content?.find((c) => c.type === "text")?.text;
  serverTimeEl.textContent = time ?? "[ERROR]";
};

// Proactively call tools when users interact with the UI
getTimeBtn.addEventListener("click", async () => {
  const result = await app.callServerTool({
    name: "get-time",
    arguments: {},
  });
  const time = result.content?.find((c) => c.type === "text")?.text;
  serverTimeEl.textContent = time ?? "[ERROR]";
});
```

The key parts:

* **`app.connect()`**: Establishes communication with the host. Call this once
  when your app initializes.
* **`app.ontoolresult`**: A callback that fires when the host pushes a tool
  result to your app (e.g., when the tool is first called and the UI renders).
* **`app.callServerTool()`**: Lets your app proactively call tools on the server.
  Keep in mind that each call involves a round-trip to the server, so design your
  UI to handle latency gracefully.
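
One way to handle that latency is to show a loading state, block repeat clicks, and recover from failures. The sketch below assumes a simplified `ToolResult` type, and `refreshTime` is a hypothetical helper. It takes the tool call as a function, so it runs without a host.

```typescript
// Simplified stand-in for the SDK's tool result type (assumption).
interface ToolResult {
  content?: { type: string; text?: string }[];
  isError?: boolean;
}

// Hypothetical helper that wraps one tool call with loading and error states.
async function refreshTime(
  callTool: () => Promise<ToolResult>,
  button: { disabled: boolean },
  output: { textContent: string | null },
): Promise<void> {
  if (button.disabled) return; // a call is already in flight
  button.disabled = true;
  output.textContent = "Loading...";
  try {
    const result = await callTool();
    const text = result.content?.find((c) => c.type === "text")?.text;
    output.textContent = result.isError || text === undefined ? "[ERROR]" : text;
  } catch {
    output.textContent = "[ERROR]"; // the request itself failed
  } finally {
    button.disabled = false; // always let the user try again
  }
}
```

In the click handler, you could pass `() => app.callServerTool({ name: "get-time", arguments: {} })`, `getTimeBtn as HTMLButtonElement`, and `serverTimeEl` as the three arguments.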

The `App` class provides additional methods for logging, opening URLs, and
updating the model's context with structured data from your app. See the full
[API documentation](https://apps.extensions.modelcontextprotocol.io/api/).
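
As a rough sketch of a context update, the app could tell the model which time the user is looking at. It calls the `updateModelContext` method, and `reportTimeShown` is a hypothetical helper.

```typescript
interface ModelContextSink {
  updateModelContext(params: {
    structuredContent: Record<string, unknown>;
  }): Promise<unknown>;
}

// Hypothetical helper: resolves to true if the update call succeeded.
async function reportTimeShown(
  app: ModelContextSink,
  time: string,
): Promise<boolean> {
  try {
    await app.updateModelContext({ structuredContent: { displayedTime: time } });
    return true;
  } catch {
    return false; // keep the UI working even if the update fails
  }
}
```

Treating the update as best effort keeps the app usable if a host rejects the request.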

## Testing your app

To test your MCP App, build the UI and start your local server:

```bash macOS/Linux theme={null}
npm run build && npm run serve
```

```powershell Windows theme={null}
npm run build; npm run serve
```

In the default configuration, your server is available at
`http://localhost:3001/mcp`. To see your app render, you also need an MCP host
that supports MCP Apps, such as Claude or the basic-host test interface.
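
Before involving a host, you may want to confirm that the server is listening. The hypothetical `isServerUp` function below is a minimal reachability check. It assumes the server answers `OPTIONS` requests, which the `cors()` middleware handles, and it does not test the MCP protocol itself.

```typescript
// Hypothetical check: true if anything answers HTTP at the given URL.
async function isServerUp(url: string, timeoutMs = 2000): Promise<boolean> {
  try {
    await fetch(url, {
      method: "OPTIONS",
      signal: AbortSignal.timeout(timeoutMs), // give up if the server hangs
    });
    return true; // any HTTP status means a server responded
  } catch {
    return false; // connection refused, timeout, or invalid URL
  }
}

isServerUp("http://localhost:3001/mcp").then((up) =>
  console.log(up ? "Server is up" : "Server is not reachable"),
);
```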

### Testing with Claude

[Claude](https://claude.ai) (web) and [Claude Desktop](https://claude.ai/download)
support MCP Apps. For local development, you need to expose your server to the
internet. Keep the server running locally and use a tool like `cloudflared` to
tunnel traffic to it.

In a separate terminal, run:

```bash theme={null}
npx cloudflared tunnel --url http://localhost:3001
```

Copy the generated URL, append `/mcp` (e.g., `https://random-name.trycloudflare.com/mcp`), and add it
as a [custom connector](https://support.anthropic.com/en/articles/11175166-getting-started-with-custom-connectors-using-remote-mcp)
in Claude: click your profile, then go to **Settings**, **Connectors**, and
**Add custom connector**.

> [!NOTE]
>
> Custom connectors are available on all Claude plans. The Free plan allows one.

![Adding a custom connector in Claude](https://mintcdn.com/mcp/GU_E-622SLWFdCrP/images/quickstart-apps/add-custom-connector.gif?s=c4ec0750413ff7575c7f9492e2713212)

Adding a custom connector in Claude
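
If you script this step, the connector URL can be derived from the tunnel's output. This sketch assumes the output contains a `trycloudflare.com` URL somewhere in its text; the `connectorUrl` helper and the sample line are hypothetical.

```typescript
// Hypothetical helper: finds the tunnel URL in text and appends /mcp.
function connectorUrl(tunnelOutput: string): string | undefined {
  const match = tunnelOutput.match(/https:\/\/[a-z0-9-]+\.trycloudflare\.com/);
  return match ? new URL("/mcp", match[0]).href : undefined;
}

// Hypothetical sample text, not real cloudflared output.
const sampleOutput = "tunnel ready at https://random-name.trycloudflare.com";
console.log(connectorUrl(sampleOutput));
// https://random-name.trycloudflare.com/mcp
```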

### Testing with the basic-host

The `ext-apps` repository includes a test host for development. Clone the repo and
install dependencies:

```bash macOS/Linux theme={null}
git clone https://github.com/modelcontextprotocol/ext-apps.git
cd ext-apps/examples/basic-host
npm install
```

```powershell Windows theme={null}
git clone https://github.com/modelcontextprotocol/ext-apps.git
cd ext-apps\examples\basic-host
npm install
```

Running `npm start` from `ext-apps/examples/basic-host/` starts the basic-host
test interface. To connect it to a specific server (e.g., one you're developing),
set the `SERVERS` environment variable to a JSON array of server URLs:

```bash macOS/Linux theme={null}
SERVERS='["http://localhost:3001/mcp"]' npm start
```

```powershell Windows theme={null}
$env:SERVERS='["http://localhost:3001/mcp"]'; npm start
```
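
Both commands wrap the same JSON array in single quotes so the shell keeps the inner double quotes intact. The hypothetical `startCommand` helper below sketches that quoting. It assumes the URLs contain no single quotes.

```typescript
// Hypothetical helper: builds the basic-host start command for either shell.
function startCommand(urls: string[], shell: "bash" | "powershell"): string {
  // Assumption: no URL contains a single quote, which would end the quoting.
  const value = `'${JSON.stringify(urls)}'`;
  return shell === "bash"
    ? `SERVERS=${value} npm start`
    : `$env:SERVERS=${value}; npm start`;
}

const serverUrls = ["http://localhost:3001/mcp"];
console.log(startCommand(serverUrls, "bash"));
// SERVERS='["http://localhost:3001/mcp"]' npm start
```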

Navigate to `http://localhost:8080`. You'll see a simple interface where you can
select a tool and call it. When you call your tool, the host fetches the UI
resource and renders it in a sandboxed iframe. You can then interact with your
app and verify that tool calls work correctly.

![Example of the QR code MCP App running with the basic host](https://mintcdn.com/mcp/GU_E-622SLWFdCrP/images/quickstart-apps/qr-code-server.gif?s=48a3b47239b8394017c0949162d63de9)

Testing the QR code MCP App with the basic host
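
Knowing the host's sequence makes failures easier to locate. The sketch below is a simplified model of that sequence, not the basic-host source: the `HostClient` and `AppFrame` interfaces and the `runTool` function are hypothetical, and only `_meta.ui.resourceUri` and the `ui://` scheme come from this guide.

```typescript
interface ToolInfo {
  name: string;
  _meta?: { ui?: { resourceUri?: string } };
}

// Hypothetical stand-in for the host's MCP client.
interface HostClient {
  callTool(name: string): Promise<string>;
  readResource(uri: string): Promise<string>;
}

// Hypothetical stand-in for the sandboxed iframe.
interface AppFrame {
  render(html: string): void;
  pushToolResult(result: string): void;
}

async function runTool(
  client: HostClient,
  tool: ToolInfo,
  frame: AppFrame,
): Promise<string> {
  const uri = tool._meta?.ui?.resourceUri;
  // Without a ui:// resource, this is an ordinary tool call with no UI.
  if (uri === undefined || !uri.startsWith("ui://")) {
    return client.callTool(tool.name);
  }
  // Render the UI as soon as its HTML arrives, while the tool call runs.
  const rendered = client.readResource(uri).then((html) => frame.render(html));
  const [result] = await Promise.all([client.callTool(tool.name), rendered]);
  // Deliver the result only after the UI has been rendered.
  frame.pushToolResult(result);
  return result;
}
```

In this model, a missing UI points to the tool's `resourceUri` or the resource handler, while a UI stuck on its placeholder text points to the tool call or the `ontoolresult` handler.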

## Learn more

* [API Documentation](https://apps.extensions.modelcontextprotocol.io/api/): Full SDK reference and API details
* [GitHub Repository](https://github.com/modelcontextprotocol/ext-apps): Source code, examples, and issue tracker
* [Specification](https://github.com/modelcontextprotocol/ext-apps/blob/main/specification/2026-01-26/apps.mdx): Technical specification for implementers

## Feedback

MCP Apps is under active development. If you encounter issues or have ideas for
improvements, open an issue on the
[GitHub repository](https://github.com/modelcontextprotocol/ext-apps/issues).
For broader discussions about the extension's direction, join the conversation
in [GitHub Discussions](https://github.com/modelcontextprotocol/ext-apps/discussions).