# MCP Apps
Source: https://modelcontextprotocol.io/extensions/apps/overview

Interactive UI applications that render inside MCP hosts like Claude Desktop

> [!TIP]
>
> For comprehensive API documentation, advanced patterns, and the full specification, visit the [official MCP Apps documentation](https://apps.extensions.modelcontextprotocol.io).

Text responses can only go so far. Sometimes users need to interact with data, not
just read about it. MCP Apps let servers return interactive HTML interfaces (data
visualizations, forms, dashboards) that render directly in the chat.

![An Excalidraw MCP App drawing a sequence diagram inside a Claude conversation](https://mintcdn.com/mcp/jbEkS7m9mV8aY_kB/images/apps/excalidraw.gif?s=c783b088f3c687e4dd4cf05c0d20f325)

Excalidraw MCP App, running in Claude

## Why not just build a web app?

You could build a standalone web app and send users a link. However, MCP Apps
offer four advantages that a separate page can't match:

* **Context preservation.** The app lives inside the conversation. Users don't
  switch tabs, lose their place, or wonder which chat thread had that dashboard.
  The UI is right there, alongside the discussion that led to it.
* **Bidirectional data flow.** Your app can call any tool on the MCP server, and
  the host can push fresh results to your app. A standalone web app would need its
  own API, authentication, and state management. MCP Apps get this via existing
  MCP patterns.
* **Integration with the host's capabilities.** The app can delegate actions to
  the host, which can then invoke the tools the user has already connected
  (subject to user consent). Instead of implementing and maintaining its own
  integrations (e.g., with email providers), the app requests an outcome (like
  "schedule this meeting") and the host routes it through those connections.
* **Security guarantees.** MCP Apps run in a sandboxed iframe controlled by the
  host. The sandbox blocks access to the parent page and the host's cookies and
  keeps the app inside its container, so hosts can render third-party apps
  without fully trusting the server author.

If your use case doesn't benefit from these properties, a regular web app might
be simpler. If you want tight integration with the LLM-based conversation, MCP
Apps are the better fit.

## How MCP Apps work

Traditional MCP tools return text, images, resources, or structured data that
the host displays as part of the conversation. MCP Apps extend this pattern: a
tool can reference an interactive UI in its definition, and the host renders
that UI in place.

The core pattern combines two MCP primitives: a tool whose metadata points to a
UI resource, and the UI resource itself, which renders data as an interactive
HTML interface.
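A minimal sketch of how the two primitives link up, written as plain objects
rather than SDK calls. The tool name `show_sales`, the URI, and the
`findUiResource` helper are hypothetical.

```typescript
interface ToolDefinition {
  name: string;
  description?: string;
  inputSchema: object;
  _meta?: { ui?: { resourceUri?: string } };
}

interface UiResource {
  uri: string;
  mimeType: string;
  text: string;
}

// Hypothetical URI shared by both primitives.
const dashboardUri = "ui://sales/dashboard.html";

// Primitive 1: a tool (hypothetical name) that points to its UI resource.
const salesTool: ToolDefinition = {
  name: "show_sales",
  description: "Show sales by region",
  inputSchema: { type: "object", properties: { region: { type: "string" } } },
  _meta: { ui: { resourceUri: dashboardUri } },
};

// Primitive 2: the UI resource that carries the HTML page.
const dashboardResource: UiResource = {
  uri: dashboardUri,
  mimeType: "text/html;profile=mcp-app",
  text: '<!doctype html><html><body><div id="chart"></div></body></html>',
};

// In-memory stand-in for the resources a server exposes.
const uiResources = new Map<string, UiResource>([
  [dashboardResource.uri, dashboardResource],
]);

// Hypothetical helper: follow the tool's reference, or return undefined if
// the tool declares no ui:// resource or the resource is unknown.
function findUiResource(tool: ToolDefinition): UiResource | undefined {
  const uri = tool._meta?.ui?.resourceUri;
  if (uri === undefined || !uri.startsWith("ui://")) return undefined;
  return uiResources.get(uri);
}
```

The URI is the only link between the two, so a tool that declares no
`resourceUri` has no UI to render and behaves like a traditional tool.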

When a large language model (LLM) decides to call a tool that supports MCP Apps,
here's what happens:

1. **UI preloading**: The tool definition includes a `_meta.ui.resourceUri`
   field pointing to a `ui://` resource. The host can preload this resource
   before the tool is called, which enables features like streaming tool inputs
   to the app.

2. **Resource fetch**: The host fetches the UI resource from the server. This
   resource contains an HTML page, often bundled with its JavaScript and CSS for
   simplicity. Apps can also load external scripts and assets from origins
   listed in the resource's `_meta.ui.csp` field.

3. **Sandboxed rendering**: Web hosts typically render the HTML inside a
   sandboxed [iframe](https://developer.mozilla.org/en-US/docs/Web/HTML/Element/iframe)
   within the conversation. The sandbox keeps the app from accessing the parent
   page. The resource's `_meta.ui` object can include `permissions` to request
   additional capabilities (e.g., microphone, camera) and `csp` to control which
   external origins the app can load resources from.

4. **Bidirectional communication**: The app and host communicate through a
   JSON-RPC protocol that forms its own dialect of MCP. Some requests and
   notifications are shared with the core protocol (e.g., `tools/call`), some
   mirror a core method (e.g., `ui/initialize`), and most are new methods with a
   `ui/` prefix. The app can request tool calls, send messages, update the
   model's context, and receive data from the host.
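Steps 2 and 3 both rely on `_meta.ui.csp`. The sketch below shows one way a host
might turn those declared origins into a deny-by-default Content Security
Policy. The chosen directives and the `buildCsp` helper are for illustration;
the specification defines the full shape and defaults.

```typescript
// Two of the fields in _meta.ui.csp.
interface UiCsp {
  resourceDomains?: string[]; // origins for scripts, styles, fonts, and images
  connectDomains?: string[]; // origins for fetch, XHR, and WebSocket
}

// The server supplies these strings, so keep only bare https/wss origins.
// This drops values that try to smuggle in extra directives with ";".
const ORIGIN_PATTERN = /^(https|wss):\/\/[a-z0-9.*-]+(:\d+)?$/i;
const keepOrigins = (values: string[] = []): string[] =>
  values.filter((value) => ORIGIN_PATTERN.test(value));

// Hypothetical helper: block everything, then allow only declared origins.
function buildCsp(csp: UiCsp = {}): string {
  const assets = keepOrigins(csp.resourceDomains);
  const connects = keepOrigins(csp.connectDomains);
  const directive = (key: string, sources: string[]): string =>
    `${key} ${sources.length > 0 ? sources.join(" ") : "'none'"}`;

  return [
    "default-src 'none'",
    // Inline code is allowed because apps are often bundled into one page.
    directive("script-src", ["'unsafe-inline'", ...assets]),
    directive("style-src", ["'unsafe-inline'", ...assets]),
    directive("font-src", assets),
    directive("img-src", ["data:", ...assets]),
    directive("connect-src", connects),
  ].join("; ");
}
```

With this approach, an app that declares no origins can still run its bundled
script but gets `connect-src 'none'`, so it cannot open its own network
connections.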

```mermaid
sequenceDiagram
    participant User
    participant Agent
    participant App as MCP App iframe
    participant Server as MCP Server

    User->>Agent: "show me analytics"
    Note over User,App: Interactive app rendered in chat
    Agent->>Server: tools/call
    Server-->>Agent: tool input/result
    Agent-->>App: tool result pushed to app
    User->>App: user interacts
    App->>Agent: tools/call request
    Agent->>Server: tools/call (forwarded)
    Server-->>Agent: fresh data
    Agent-->>App: fresh data
    Note over User,App: App updates with new data
    App-->>Agent: context update
```

The app stays isolated from the host page but can still call MCP tools by
sending requests over the `postMessage` channel, which the host mediates.
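The forwarding step in the diagram can be sketched as a small host-side handler:
take a `tools/call` request from the app, pass it to the server, and reply with
the same JSON-RPC `id`. `handleAppRequest` and the `callTool` callback are
hypothetical; in a real host, `callTool` would wrap the host's MCP client.

```typescript
interface AppRequest {
  jsonrpc: "2.0";
  id: number;
  method: string;
  params?: unknown;
}

type HostReply =
  | { jsonrpc: "2.0"; id: number; result: unknown }
  | { jsonrpc: "2.0"; id: number; error: { code: number; message: string } };

// Hypothetical: forwards tools/call params to the MCP server.
type CallTool = (params: unknown) => Promise<unknown>;

// Hypothetical helper: only tools/call is handled in this sketch.
async function handleAppRequest(
  request: AppRequest,
  callTool: CallTool,
): Promise<HostReply> {
  const { id, method, params } = request;
  if (method !== "tools/call") {
    // -32601 is the JSON-RPC 2.0 "Method not found" code.
    return { jsonrpc: "2.0", id, error: { code: -32601, message: "Method not found" } };
  }
  try {
    return { jsonrpc: "2.0", id, result: await callTool(params) };
  } catch (err) {
    // -32603 is the JSON-RPC 2.0 "Internal error" code.
    const message = err instanceof Error ? err.message : String(err);
    return { jsonrpc: "2.0", id, error: { code: -32603, message } };
  }
}
```

Echoing the `id` lets the app match each reply to its request even when several
calls are in flight at once.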

## When to use MCP Apps

MCP Apps are a good fit when your use case involves:

**Exploring complex data.** A user asks "show me sales by region." A text
response might list numbers, but an MCP App can render an interactive map where
users click regions to drill down, hover for details, and toggle between
metrics, all without additional prompts.

**Configuring with many options.** Setting up a deployment involves dozens of
interdependent choices. Rather than a back-and-forth conversation ("Which
region?" "What instance size?" "Enable autoscaling?"), an MCP App presents a
form where users see all options at once, with validation and defaults.

**Viewing rich media.** When a user asks to review a PDF, see a 3D model, or
preview generated images, text descriptions fall short. An MCP App embeds the
actual viewer (pan, zoom, rotate) directly in the conversation.

**Real-time monitoring.** A dashboard showing live metrics, logs, or system
status needs continuous updates. An MCP App stays connected to the host while it
is displayed, so it can refresh as data changes without the user asking "what's
the status now?"

**Multi-step workflows.** Approving expense reports, reviewing code changes, or
triaging issues involves examining items one by one. An MCP App provides
navigation controls, action buttons, and state that persists across
interactions.
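For the monitoring case, one simple approach (an assumption here, not the only
option) is to poll a tool on a timer and re-render each result. `startPolling`
is a hypothetical helper, and `fetchStatus` stands in for a `tools/call` request
sent through the host.

```typescript
// Hypothetical helper: fetch immediately, then again intervalMs after each
// attempt finishes. Returns a function that stops the loop.
function startPolling<T>(
  fetchStatus: () => Promise<T>,
  render: (value: T) => void,
  intervalMs: number,
): () => void {
  let stopped = false;
  let timer: ReturnType<typeof setTimeout> | undefined;

  const tick = async (): Promise<void> => {
    try {
      const value = await fetchStatus();
      if (!stopped) render(value); // ignore results that arrive after stopping
    } catch (err) {
      console.error("poll failed", err); // log and try again next interval
    }
    if (!stopped) timer = setTimeout(tick, intervalMs);
  };

  void tick();
  return () => {
    stopped = true;
    if (timer !== undefined) clearTimeout(timer);
  };
}
```

Scheduling the next call only after the previous one settles, rather than using
`setInterval`, keeps slow tool calls from overlapping.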

## Security model

MCP Apps run in a sandboxed
[iframe](https://developer.mozilla.org/docs/Web/HTML/Element/iframe), which
provides strong isolation from the host application. The sandbox prevents your
app from accessing the parent window's
[DOM](https://developer.mozilla.org/docs/Web/API/Document_Object_Model), reading
the host's cookies or local storage, navigating the parent page, or executing
scripts in the parent context.
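These restrictions map onto the iframe `sandbox` attribute, where everything is
denied unless a token re-enables it. A minimal sketch, assuming the host loads
the page through `srcdoc`; `configureSandbox` is hypothetical, and a real host
may need more layers (such as an intermediate frame on a separate origin), so
check the specification for the required setup.

```typescript
// The one method needed from an HTMLIFrameElement, so the sketch has no DOM
// dependency.
interface AttributeTarget {
  setAttribute(key: string, value: string): void;
}

// Hypothetical helper for a freshly created iframe.
function configureSandbox(frame: AttributeTarget, html: string): void {
  // allow-scripts lets the app run. Omitting allow-same-origin gives it an
  // opaque origin (no parent DOM, host cookies, or host local storage), and
  // omitting allow-top-navigation stops it from navigating the parent page.
  frame.setAttribute("sandbox", "allow-scripts");
  // Set the content last so the sandbox flags apply to the first load.
  frame.setAttribute("srcdoc", html);
}

// In a browser:
//   const frame = document.createElement("iframe");
//   configureSandbox(frame, appHtml);
//   document.body.append(frame);
```

For `srcdoc` content, combining `allow-scripts` with `allow-same-origin` would
give the app the host's origin and let it remove its own sandbox, which is why
the second token is left out.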

All communication between your app and the host goes through the
[postMessage API](https://developer.mozilla.org/docs/Web/API/Window/postMessage).
The host controls which capabilities your app can access. For example, a host
might restrict which tools an app can call or disable the `sendOpenLink` capability.
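A host could enforce such limits with a check on every incoming message. In this
sketch, `HostPolicy` and `isAllowed` are hypothetical, and `ui/open-link` is
assumed to be the method behind `sendOpenLink`. A real host would list more
methods than the three shown.

```typescript
// Hypothetical per-app policy chosen by the host.
interface HostPolicy {
  allowedTools: Set<string>;
  allowOpenLink: boolean;
}

// The two MessageEvent fields the check needs.
interface FrameMessage {
  source: unknown;
  data: unknown;
}

type RpcShape = { jsonrpc?: unknown; method?: unknown; params?: { name?: unknown } };

// appWindow would be the iframe's contentWindow in a browser.
function isAllowed(message: FrameMessage, appWindow: unknown, policy: HostPolicy): boolean {
  if (message.source !== appWindow) return false; // not from this app's frame
  if (typeof message.data !== "object" || message.data === null) return false;

  const rpc = message.data as RpcShape;
  if (rpc.jsonrpc !== "2.0") return false;

  switch (rpc.method) {
    case "ui/initialize":
      return true;
    case "tools/call": {
      const toolName = rpc.params?.name;
      return typeof toolName === "string" && policy.allowedTools.has(toolName);
    }
    case "ui/open-link": // assumption: verify the method name in the spec
      return policy.allowOpenLink;
    default:
      return false; // deny anything not listed above
  }
}
```

The check compares `source` rather than `origin` because a frame with an opaque
origin reports its origin as the string `"null"`, which does not identify which
frame sent the message.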

Together, the sandbox and the host's controls are designed to keep an app from
reaching the host or the user's data except through channels the host permits.

## Framework support

MCP Apps use their own dialect of MCP, built on JSON-RPC like the core protocol.
Some messages are shared with regular MCP (e.g., `tools/call`), while others are
specific to apps (e.g., `ui/initialize`). The transport is
[postMessage](https://developer.mozilla.org/docs/Web/API/Window/postMessage)
instead of stdio or HTTP. Since it's all standard web primitives, you can use any
framework or none at all.

The `App` class from `@modelcontextprotocol/ext-apps` is a convenience wrapper,
not a requirement. You can implement the
[postMessage protocol](https://github.com/modelcontextprotocol/ext-apps/blob/main/specification/2026-01-26/apps.mdx)
directly if you prefer to avoid dependencies or need tighter control.
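To give a sense of what the direct route involves, here is a minimal sketch of
the request/response plumbing on the app side. `HostClient` is a hypothetical
class, not part of the SDK, and it leaves out the initialization handshake and
message parameters that the specification defines.

```typescript
interface RpcMessage {
  id?: number;
  method?: string;
  params?: unknown;
  result?: unknown;
  error?: { code: number; message: string };
}

interface PendingCall {
  resolve: (value: unknown) => void;
  reject: (reason: Error) => void;
}

// Hypothetical JSON-RPC client; the transport is injected as a callback.
class HostClient {
  onHostMessage: (message: RpcMessage) => void = () => {};
  private nextId = 1;
  private readonly pending = new Map<number, PendingCall>();
  private readonly post: (message: unknown) => void;

  constructor(post: (message: unknown) => void) {
    this.post = post;
  }

  // Send a request and resolve when a reply with the same id arrives.
  request(method: string, params?: unknown): Promise<unknown> {
    const id = this.nextId++;
    return new Promise((resolve, reject) => {
      this.pending.set(id, { resolve, reject });
      this.post({ jsonrpc: "2.0", id, method, params });
    });
  }

  // Feed every message from the host through here.
  receive(message: RpcMessage): void {
    if (message.method !== undefined) {
      this.onHostMessage(message); // host-initiated request or notification
      return;
    }
    if (message.id === undefined) return;
    const call = this.pending.get(message.id);
    if (call === undefined) return; // reply to an unknown request
    this.pending.delete(message.id);
    if (message.error) call.reject(new Error(message.error.message));
    else call.resolve(message.result);
  }
}

// Inside the iframe:
//   const client = new HostClient((m) => window.parent.postMessage(m, "*"));
//   window.addEventListener("message", (e) => {
//     if (e.source === window.parent) client.receive(e.data);
//   });
```

Nothing here depends on a UI framework: a component would call
`client.request("tools/call", ...)` and render whatever comes back.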

The [examples directory](https://github.com/modelcontextprotocol/ext-apps/tree/main/examples)
includes starter templates for React, Vue, Svelte, Preact, Solid, and vanilla
JavaScript. They demonstrate recommended patterns for each framework, but they
are examples rather than requirements, so choose whatever works best for your
use case.

## Client support

> [!NOTE]
>
> MCP Apps is an extension to the [core MCP specification](/specification/latest). Host support varies by client.

See the [client matrix](/extensions/client-matrix) for the clients that support MCP Apps.

If you're building an MCP client and want to support MCP Apps, you have two options:

1. **Use a framework**: The [`@mcp-ui/client`](https://github.com/MCP-UI-Org/mcp-ui)
   package provides React components for rendering and interacting with MCP Apps
   views in your host application. See the
   [MCP-UI documentation](https://mcpui.dev/) for usage details.

2. **Build on AppBridge**: The SDK includes an
   [**AppBridge**](https://apps.extensions.modelcontextprotocol.io/api/modules/app-bridge.html)
   module that handles rendering apps in sandboxed iframes, message passing, tool
   call proxying, and security policy enforcement. The
   [basic-host example](https://github.com/modelcontextprotocol/ext-apps/tree/main/examples/basic-host)
   shows how to integrate it.

See the [API documentation](https://apps.extensions.modelcontextprotocol.io/api/)
for implementation details.

## Examples

The [ext-apps repository](https://github.com/modelcontextprotocol/ext-apps/tree/main/examples)
includes ready-to-run examples demonstrating different use cases:

* **3D and visualization**:
  [map-server](https://github.com/modelcontextprotocol/ext-apps/tree/main/examples/map-server)
  (CesiumJS globe),
  [threejs-server](https://github.com/modelcontextprotocol/ext-apps/tree/main/examples/threejs-server)
  (Three.js scenes),
  [shadertoy-server](https://github.com/modelcontextprotocol/ext-apps/tree/main/examples/shadertoy-server)
  (shader effects)
* **Data exploration**:
  [cohort-heatmap-server](https://github.com/modelcontextprotocol/ext-apps/tree/main/examples/cohort-heatmap-server),
  [customer-segmentation-server](https://github.com/modelcontextprotocol/ext-apps/tree/main/examples/customer-segmentation-server),
  [wiki-explorer-server](https://github.com/modelcontextprotocol/ext-apps/tree/main/examples/wiki-explorer-server)
* **Business applications**:
  [scenario-modeler-server](https://github.com/modelcontextprotocol/ext-apps/tree/main/examples/scenario-modeler-server),
  [budget-allocator-server](https://github.com/modelcontextprotocol/ext-apps/tree/main/examples/budget-allocator-server)
* **Media**:
  [pdf-server](https://github.com/modelcontextprotocol/ext-apps/tree/main/examples/pdf-server),
  [video-resource-server](https://github.com/modelcontextprotocol/ext-apps/tree/main/examples/video-resource-server),
  [sheet-music-server](https://github.com/modelcontextprotocol/ext-apps/tree/main/examples/sheet-music-server),
  [say-server](https://github.com/modelcontextprotocol/ext-apps/tree/main/examples/say-server)
  (text-to-speech)
* **Utilities**:
  [qr-server](https://github.com/modelcontextprotocol/ext-apps/tree/main/examples/qr-server),
  [system-monitor-server](https://github.com/modelcontextprotocol/ext-apps/tree/main/examples/system-monitor-server),
  [transcript-server](https://github.com/modelcontextprotocol/ext-apps/tree/main/examples/transcript-server)
  (speech-to-text)
* **Starter templates**:
  [React](https://github.com/modelcontextprotocol/ext-apps/tree/main/examples/basic-server-react),
  [Vue](https://github.com/modelcontextprotocol/ext-apps/tree/main/examples/basic-server-vue),
  [Svelte](https://github.com/modelcontextprotocol/ext-apps/tree/main/examples/basic-server-svelte),
  [Preact](https://github.com/modelcontextprotocol/ext-apps/tree/main/examples/basic-server-preact),
  [Solid](https://github.com/modelcontextprotocol/ext-apps/tree/main/examples/basic-server-solid),
  [vanilla JavaScript](https://github.com/modelcontextprotocol/ext-apps/tree/main/examples/basic-server-vanillajs)

To start building your own MCP App, see the [build guide](/extensions/apps/build).